# [Agent Name]

One-sentence description of what this agent does and who it's for.

---

## The scenario

Describe what's in the mock data and what situation the agent is handling.

- What does a human doing this job have open on their screen?
- What decision are they trying to make?

---

## How to run

```bash
# Replace <name> with this agent's name (no angle brackets).
./workshop breakout <name>
```

---

## What to tinker with

### Component selection

- Try adding [sub-agent X]. Does it improve [specific thing]?
- Try removing [tool category Y]. What breaks without it?
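
Removing one component at a time makes it easier to tell which one caused a change. A minimal sketch that lists those leave-one-out combinations; the `without` helper is hypothetical and not part of `./workshop`.

```bash
# Component names from the workshop toolbox; replace with this agent's sub-agents and tools.
components="knowledge summarizer memory"

# Hypothetical helper: print every component except the one named in $1.
without() {
  kept=""
  for item in $components; do
    [ "$item" = "$1" ] || kept="$kept $item"
  done
  echo "${kept# }"  # strip the leading space
}

# Print one line per combination to try.
for c in $components; do
  echo "drop $c -> $(without "$c")"
done
```

This assumes component names contain no spaces, since the list is split on whitespace.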

### The system prompt

- [Specific thing to tune]: what changes in the agent's behavior?
- [Another specific thing]: does stating it explicitly in the prompt help?

### Good test prompts

- "The default task"
- "A variation that tests a different path"
- "Something that should be easy"
- "Something that should be hard"
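
Rerunning the same prompts after each change keeps the results comparable. A minimal sketch that saves one response per prompt; `run_agent` is a hypothetical stub, since how prompts reach the agent depends on your setup, and the file names are illustrative.

```bash
# Hypothetical stub: swap in whatever actually sends a prompt to the agent.
run_agent() {
  echo "response to: $1"
}

out_dir=$(mktemp -d)  # fresh directory for this run
i=0
while IFS= read -r prompt; do
  i=$((i + 1))
  # Redirect stdin so the agent cannot consume the remaining prompts.
  run_agent "$prompt" > "$out_dir/prompt-$i.txt" < /dev/null
done <<'EOF'
The default task
A variation that tests a different path
Something that should be easy
Something that should be hard
EOF

echo "saved $i responses in $out_dir"
```

Running it before and after a change leaves two directories you can compare with `diff -r`.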

---

## The edge case to watch

Describe the scenario where the obvious move is wrong.

- What does a lazy agent do?
- What does a well-prompted agent do?
- Where's the signal hidden in the data?
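
One rough way to check whether the agent found the hidden signal is to search its saved response for a telltale phrase. A minimal sketch, assuming the response is in a text file; the phrase, the sample responses, and `check_response` are all hypothetical.

```bash
# Hypothetical phrase; use wording that only appears if the signal was found.
signal="already refunded"

# Hypothetical helper: case-insensitive, fixed-string search of the file in $1.
check_response() {
  if grep -qiF -- "$signal" "$1"; then
    echo "caught"
  else
    echo "missed"
  fi
}

# Two made-up responses to exercise the check.
lazy=$(mktemp)
careful=$(mktemp)
echo "Issuing a refund now." > "$lazy"
echo "This order was Already Refunded, so no action is needed." > "$careful"

check_response "$lazy"     # prints "missed"
check_response "$careful"  # prints "caught"
```

A phrase match is only a first pass: it misses paraphrases, so read the response before trusting the result.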
